# Claude Agent SDK Hello World

A minimal example showing how to use the Claude Agent SDK to build an autonomous agent powered by Claude.

## Overview

The Claude Agent SDK lets you build AI agents programmatically on top of Claude. It spawns Claude Code as a subprocess and communicates with it to execute tasks autonomously.

## Installation

```bash
npm install @anthropic-ai/claude-agent-sdk typescript @types/node tsx zod
```

## Setup

1. Set your Anthropic API key as an environment variable:

   ```bash
   export ANTHROPIC_API_KEY="your-api-key"
   ```

2. Create the required directory structure:

   ```bash
   mkdir -p agent/custom_scripts
   ```

The `agent` directory is the agent's working directory. Any JavaScript or TypeScript files the agent writes must go in `custom_scripts`; the example enforces this with a hook.
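
Both setup steps can also be checked from code before the agent starts. The sketch below is one way to do that; `prepareWorkspace` is a hypothetical helper, not part of the SDK or the example.

```typescript
import { mkdirSync } from 'node:fs';
import { resolve } from 'node:path';

// Hypothetical helper: fails early without an API key, then creates the directories.
function prepareWorkspace(
  baseDir: string,
  env: Record<string, string | undefined>
): { agentDir: string; scriptsDir: string } {
  if (!env.ANTHROPIC_API_KEY) {
    throw new Error('ANTHROPIC_API_KEY is not set');
  }

  const agentDir = resolve(baseDir, 'agent');
  const scriptsDir = resolve(agentDir, 'custom_scripts');

  // Like `mkdir -p`: creates missing parents and succeeds if the directory already exists.
  mkdirSync(scriptsDir, { recursive: true });

  return { agentDir, scriptsDir };
}
```

Call it as `prepareWorkspace(process.cwd(), process.env)` and pass the returned `agentDir` as the `cwd` option.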

## How It Works

### Basic Structure

The SDK exposes a `query()` function that returns an async iterable of messages:

```typescript
import { query } from '@anthropic-ai/claude-agent-sdk';

const q = query({
  prompt: 'Your prompt here',
  options: { /* configuration */ }
});

for await (const message of q) {
  // Process messages
}
```

### Key Components

#### 1. Query Options

- **`maxTurns`**: Maximum number of conversation turns (default: 100)
- **`cwd`**: Working directory for the agent (must exist)
- **`model`**: Claude model to use (`"sonnet"`, `"opus"`, `"haiku"`, or `"inherit"`)
- **`executable`**: Node.js binary used to launch the subprocess, either `"node"` or a path (use `process.execPath` for the current runtime)
- **`allowedTools`**: Array of tool names the agent can use
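
Put together, these options might look like the following sketch. The option names come from the list above; the specific values (turn limit, model, tool list) are illustrative assumptions rather than the example's own settings.

```typescript
import { resolve } from 'node:path';

// Illustrative values only; adjust them to your task.
const options = {
  maxTurns: 10,                    // Cap on conversation turns
  cwd: resolve('agent'),           // Absolute path; the directory must already exist
  model: 'sonnet',
  executable: process.execPath,    // The Node.js binary running this script
  allowedTools: ['Read', 'Write', 'Edit', 'Glob', 'Grep']
};
```

Pass the object as `query({ prompt, options })`.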

#### 2. Available Tools

The tools available to the agent include:

- **File operations**: `Read`, `Write`, `Edit`, `MultiEdit`, `NotebookEdit`
- **Search**: `Glob`, `Grep`, `WebSearch`
- **Execution**: `Bash`, `Task`
- **Utilities**: `TodoWrite`, `WebFetch`, `BashOutput`, `KillBash`
- **Planning**: `ExitPlanMode`
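
Most tasks need only a subset of these tools. A minimal sketch of building `allowedTools` per task follows; the `toolsFor` helper, the task names, and the grouping are hypothetical.

```typescript
// Hypothetical presets built from the tool names listed above.
const readOnlyTools = ['Read', 'Glob', 'Grep'];
const editingTools = [...readOnlyTools, 'Write', 'Edit', 'MultiEdit'];

// Returns a fresh array so callers can extend it without mutating the presets.
function toolsFor(task: 'review' | 'edit'): string[] {
  return task === 'review' ? [...readOnlyTools] : [...editingTools];
}
```

For example, `allowedTools: toolsFor('review')` lists no tool that modifies files or runs commands.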

#### 3. Hooks

Hooks let you intercept and control tool usage. The example includes a `PreToolUse` hook that allows `.js` and `.ts` files to be written only to the `custom_scripts` directory. The hook has this shape:

```typescript
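import type { HookJSONOutput } from '@anthropic-ai/claude-agent-sdk';

const options = {
  hooks: {
    PreToolUse: [
      {
        // Run this hook only for the tools that write to files
        matcher: "Write|Edit|MultiEdit",
        hooks: [
          async (input: any): Promise<HookJSONOutput> => {
            // Validation logic goes here
            // Return { decision: 'block', stopReason: '...', continue: false } to deny
            // Return { continue: true } to allow
            return { continue: true };
          }
        ]
      }
    ]
  }
};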
```
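
The validation logic could be written roughly as follows. This is a sketch rather than the example's own code: `checkScriptPath`, `enforceScriptsDir`, and the simplified `HookResult` type are hypothetical, and it assumes the target path arrives as `input.tool_input.file_path`.

```typescript
import { extname, isAbsolute, relative, resolve, sep } from 'node:path';

// Hypothetical, simplified stand-in for the SDK's HookJSONOutput type.
type HookResult = { continue: boolean; decision?: 'block'; stopReason?: string };

// Hypothetical helper: decides whether a write to filePath is allowed.
function checkScriptPath(filePath: string, agentDir: string): HookResult {
  // Only .js and .ts files are restricted.
  if (!['.js', '.ts'].includes(extname(filePath).toLowerCase())) {
    return { continue: true };
  }

  // resolve() collapses ".." segments; relative paths are taken from agentDir.
  const scriptsDir = resolve(agentDir, 'custom_scripts');
  const rel = relative(scriptsDir, resolve(agentDir, filePath));

  // A path outside scriptsDir climbs out with ".." (or is absolute on another Windows drive).
  const outside = rel === '..' || rel.startsWith(`..${sep}`) || isAbsolute(rel);
  if (outside) {
    return {
      decision: 'block',
      stopReason: `Script files must be written to ${scriptsDir}`,
      continue: false
    };
  }
  return { continue: true };
}

// Assumption: Write, Edit, and MultiEdit pass their target as tool_input.file_path.
const enforceScriptsDir = async (input: any): Promise<HookResult> =>
  checkScriptPath(input.tool_input?.file_path ?? '', resolve('agent'));
```

Comparing with `relative()` instead of a string prefix rejects sibling directories such as `custom_scripts_old` and paths like `custom_scripts/../app.ts`. The check does not follow symlinks, and it only covers tools named in the matcher, so files created through `Bash` are not affected.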

#### 4. Message Types

The SDK returns three types of messages:

- **`system`**: System-level messages and prompts
- **`assistant`**: Claude's responses (contains the actual message content)
- **`result`**: Tool execution results

To extract Claude's text response:

```typescript
if (message.type === 'assistant' && message.message) {
  const textContent = message.message.content.find((c: any) => c.type === 'text');
  if (textContent && 'text' in textContent) {
    console.log(textContent.text);
  }
}
```
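
Because `find` stops at the first match, any further text blocks in the same message are skipped. The sketch below gathers every text block across a stream. It runs offline: `collectText`, `mockQuery`, and the simplified types are hypothetical stand-ins for `query()` and the SDK's own message types.

```typescript
// Hypothetical, simplified message shapes; the SDK's types carry more fields.
type ContentBlock = { type: string; text?: string };
type Message = { type: string; message?: { content: ContentBlock[] } };

// Collects every text block from every assistant message, in order.
async function collectText(stream: AsyncIterable<Message>): Promise<string[]> {
  const texts: string[] = [];
  for await (const msg of stream) {
    if (msg.type !== 'assistant' || !msg.message) continue;
    for (const block of msg.message.content) {
      if (block.type === 'text' && block.text !== undefined) {
        texts.push(block.text);
      }
    }
  }
  return texts;
}

// Hypothetical stand-in for query() that yields made-up messages.
async function* mockQuery(): AsyncGenerator<Message> {
  yield { type: 'system' };
  yield {
    type: 'assistant',
    message: {
      content: [
        { type: 'text', text: 'Hello' },
        { type: 'tool_use' },
        { type: 'text', text: 'World' }
      ]
    }
  };
  yield { type: 'result' };
}

collectText(mockQuery()).then((texts) => console.log(texts.join(' '))); // prints "Hello World"
```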

### Architecture

1. The SDK spawns the Claude Code CLI as a subprocess
2. It uses the Node.js binary specified in `executable` (defaults to `"node"`)
3. The SDK communicates with the subprocess over stdin/stdout
4. The agent runs in the specified `cwd` directory
5. Hooks can intercept and modify tool calls before execution
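
Steps 1 to 4 can be pictured with a toy parent and child process. This is not the SDK's protocol: `runChild`, the echo script, and the JSON payload are hypothetical, and a single blocking request and response replaces the SDK's ongoing message stream.

```typescript
import { spawnSync } from 'node:child_process';

// Hypothetical child: reads one JSON request from stdin, writes one JSON reply to stdout.
const childScript = `
let input = '';
process.stdin.on('data', (chunk) => (input += chunk));
process.stdin.on('end', () => {
  const { prompt } = JSON.parse(input);
  process.stdout.write(JSON.stringify({ echo: prompt, cwd: process.cwd() }));
});
`;

// Hypothetical parent: launches the child with the given binary and working directory.
function runChild(executable: string, cwd: string, prompt: string): { echo: string; cwd: string } {
  const result = spawnSync(executable, ['-e', childScript], {
    cwd,                                 // Directory the child runs in
    input: JSON.stringify({ prompt }),   // Written to the child's stdin
    encoding: 'utf8'
  });
  if (result.error) throw result.error;  // For example, ENOENT when spawning fails
  return JSON.parse(result.stdout);
}

console.log(runChild(process.execPath, process.cwd(), 'hello'));
```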

## Running the Example

```bash
npx tsx hello-world.ts
```

## Common Issues

### "Failed to spawn Claude Code process: spawn node ENOENT"

**Solution**: Set the `executable` option to `node`:

```typescript
options: {
  executable: "node",
  // ... other options
}
```

### "ENOENT" errors on spawn

**Solution**: Node.js also reports `ENOENT` when the working directory of a spawned process is missing. Ensure the `cwd` directory exists:

```bash
mkdir -p agent
```
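
A missing binary and a missing `cwd` both surface as `ENOENT`, so it can help to test them separately. A minimal sketch follows; `diagnoseSpawn` and its messages are hypothetical, and it assumes the executable accepts `--version`, as `node` does.

```typescript
import { spawnSync } from 'node:child_process';
import { existsSync } from 'node:fs';

// Hypothetical helper: reports which of the two ENOENT causes applies.
function diagnoseSpawn(executable: string, cwd: string): string {
  // Check cwd first so that a later ENOENT points at the executable.
  if (!existsSync(cwd)) {
    return `cwd does not exist: ${cwd}`;
  }

  // Assumption: the executable exits quickly when called with --version.
  const { error } = spawnSync(executable, ['--version'], { cwd });
  if (!error) return 'ok';

  const code = (error as Error & { code?: string }).code;
  return code === 'ENOENT'
    ? `executable not found: ${executable}`
    : `spawn failed: ${error.message}`;
}

console.log(diagnoseSpawn('node', 'agent'));
```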

### Permission errors for file operations

**Solution**: Check that no hook is blocking the call and that the tool the agent needs is listed in `allowedTools`.
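
A small script can narrow down which of the two settings to inspect. In this sketch, `explainToolAccess` is hypothetical, and it handles matchers that are a plain `|`-separated list of exact tool names like `"Write|Edit|MultiEdit"`; a matcher can also be a regex or be omitted, which this helper doesn't cover.

```typescript
// Hypothetical helper: points at the setting most likely to affect a given tool.
function explainToolAccess(tool: string, allowedTools: string[], matchers: string[]): string {
  if (!allowedTools.includes(tool)) {
    return `${tool} is missing from allowedTools`;
  }

  // A pipe-separated matcher is a list of exact tool names joined by "|".
  const hit = matchers.find((m) => m.split('|').includes(tool));
  return hit
    ? `${tool} is allowed, but hooks under "${hit}" may block it`
    : `${tool} is allowed and no matcher applies`;
}

// prints "Write is missing from allowedTools"
console.log(explainToolAccess('Write', ['Read', 'Edit'], ['Write|Edit|MultiEdit']));
```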

## Resources

- [Claude Agent SDK Documentation](https://docs.claude.com/en/api/agent-sdk/overview)
- [GitHub Repository](https://github.com/anthropics/claude-agent-sdk-typescript)
- [Anthropic Engineering Blog](https://www.anthropic.com/engineering/building-agents-with-the-claude-agent-sdk)
